# merchant-agent/runtime-agent-sdk (package `merchant_agent_sdk`)

The merchant agent on the [Claude Agent SDK](https://pypi.org/project/claude-agent-sdk/).
The SDK runs the loop, caching, and skill loading. This package supplies the same static
prompt, skills, tool contracts, and executor as `../runtime-messages-api/`, plus a console
that approves staged changes. Choose it when your host consumes a finished turn and you want
to build on the SDK's loop.

```
                 Claude Code CLI, started by the SDK
                 loop · caching · Skill tool reading .claude/skills/<flow>/SKILL.md
                            │  mcp__merchant__* calls
                            ▼
   your process   merchant_tools.py: in-process MCP server over MerchantToolExecutor
                  agent.py: make_options() builds the options; run_turn() sends and collects
                  MerchantBackend: MockRetailMerchant by default; yours in production
```
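
The arrow in the diagram carries tool calls named `mcp__merchant__<tool>`. A minimal sketch of
how such a name maps back to one executor call; the SDK's MCP layer does this routing in
practice, and `StubExecutor`, `route`, and the handler table are hypothetical stand-ins, not
the `MerchantToolExecutor` API.

```python
PREFIX = "mcp__merchant__"


class StubExecutor:
    """Hypothetical stand-in for MerchantToolExecutor: a name-to-handler table."""

    def __init__(self, handlers):
        self.handlers = handlers

    def execute(self, name, args):
        return self.handlers[name](args)


def route(executor, qualified_name, args):
    """Hypothetical helper: strip the server prefix and run the bare tool name."""
    if not qualified_name.startswith(PREFIX):
        raise ValueError(f"not a merchant tool: {qualified_name}")
    return executor.execute(qualified_name[len(PREFIX):], args)


# The handler body is a placeholder, not real store data.
executor = StubExecutor({"get_business_snapshot": lambda args: {"stub": True}})
snapshot = route(executor, "mcp__merchant__get_business_snapshot", {})
```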

## Setup

`scripts/install.sh` installs this package with its dependencies;
`claude-agent-sdk` bundles the CLI it starts. Credentials: `ANTHROPIC_API_KEY`, or an
already authenticated Claude Code installation. Other platforms:
[`docs/deployment.md`](../../docs/deployment.md).

## Run

```bash
python merchant-agent/runtime-agent-sdk/main.py                        # chat with the mock store
python merchant-agent/runtime-agent-sdk/main.py --once "how did last week go"
```

The console prints the reply, each presentation payload as JSON, the tools called, and
the cost. In interactive mode it is the approval host: after each turn it asks `y/N` for
every change the turn staged, and `apply_change` succeeds only for a change approved at
that prompt. `--no-host-approval` sets `require_host_approval=False`, so an approval typed
into the chat is enough to apply the change. `--once` never shows the approval prompt, so
anything it stages stays staged. In code:

```python
from claude_agent_sdk import ClaudeSDKClient
from merchant_agent_sdk import make_options, run_turn

options, toolset = make_options(backend=MyMerchantBackend())     # backend defaults to the mock
async with ClaudeSDKClient(options=options) as client:
    result = await run_turn(client, "Mark down the slow movers", toolset=toolset)
    result.text          # the reply
    result.ui            # [{"component": ..., "payload": ...}] to render
    result.tool_calls    # tool names in call order
    for change in toolset.pending_host_approvals():              # staged, no mark yet
        if operator_approved(change):                            # your surface
            toolset.host_approve(change.change_id)               # then ask the agent to apply it
            ...
            toolset.host_clear(change.change_id)                 # and clear the mark once that turn returns
```
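
The approval rule itself is small. A minimal sketch that keeps each mark as a change id held
in a set; the set, `ApprovalGate`, `stage`, and the boolean result of `apply_change` are the
sketch's own, and the real toolset returns change objects rather than bare ids.

```python
class ApprovalGate:
    """Hypothetical model of the host-approval marks, not the MerchantToolset class."""

    def __init__(self, require_host_approval=True):
        self.require_host_approval = require_host_approval
        self.staged = []      # change ids waiting to be applied
        self.marks = set()    # change ids the host has approved

    def stage(self, change_id):
        self.staged.append(change_id)

    def pending_host_approvals(self):
        # Staged, with no mark yet.
        return [c for c in self.staged if c not in self.marks]

    def host_approve(self, change_id):
        self.marks.add(change_id)

    def host_clear(self, change_id):
        self.marks.discard(change_id)

    def apply_change(self, change_id):
        # With require_host_approval on, succeeds only for ids the host marked approved.
        if change_id not in self.staged:
            return False
        if self.require_host_approval and change_id not in self.marks:
            return False
        self.staged.remove(change_id)
        return True


gate = ApprovalGate()
gate.stage("chg-1")                      # hypothetical id
refused = gate.apply_change("chg-1")     # False: no mark yet
gate.host_approve("chg-1")
applied = gate.apply_change("chg-1")     # True: marked by the host
gate.host_clear("chg-1")
```

Clearing the mark when the apply turn returns scopes each approval to that one turn, so a
change the agent did not apply goes back to the pending list.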

`make_options` also takes `config`, `session_id`, `merchant_id`, `operator`, `max_turns`, and
`skills_dir` (a project's own skills directory in place of `../skills`); `operator` is the value
the backend stamps on the changes this conversation stages. The returned toolset holds the
session's provenance state, the approval marks, and an in-memory `MemoryStore`. A host with
durable memory constructs `MerchantToolset(memory_store=...)` itself and builds the options the
way `agent.py` does.
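
One way a host might fill those arguments per conversation is sketched here. It assumes they
are accepted as keywords and that omitting one keeps its default; `session_kwargs` and the
values are hypothetical.

```python
def session_kwargs(session_id, merchant_id, operator, max_turns=None, skills_dir=None):
    """Hypothetical helper: collect make_options keywords, dropping unset ones."""
    kwargs = {
        "session_id": session_id,
        "merchant_id": merchant_id,
        "operator": operator,        # stamped on every change this conversation stages
        "max_turns": max_turns,
        "skills_dir": skills_dir,    # replaces ../skills when set
    }
    # Assumption: leaving a keyword out lets make_options apply its own default.
    return {key: value for key, value in kwargs.items() if value is not None}


# Hypothetical values; a host would pass these on as make_options(**kwargs).
kwargs = session_kwargs("sess-1", "store-1", "operator-1", max_turns=8)
```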

## What is reused

- Skills: `ensure_project_skills` links `../skills/*` into this directory's gitignored
  `.claude/skills/`, and the options allow the `Skill` tool for those names. The static
  prompt from `merchant_agent.prompt` carries the same skill index, plus `SKILL_TOOL_ADAPTER`
  (`commerce_common/agent_sdk.py`), which points the model at `Skill` instead of `load_skill`.
- Tools: `merchant_tools.py` registers every contract in `merchant_agent.tools.registry`
  except `load_skill` and `run_analysis`, descriptions and schemas included, and executes
  each call through `MerchantToolExecutor`. The options allow-list those names under
  `permission_mode="dontAsk"` and mount no built-in tool besides `Skill` (plus `Task`, the
  delegation transport, when analysis is enabled).
- Backend: any `MerchantBackend`, passed to `make_options`.
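
The skill links and the tool allow-list can be sketched as two small functions. This assumes
symlinks, one `SKILL.md` per skill directory, and a bare `Skill` entry in the list (the real
options scope it to the linked names); `link_skills` and `allowed_tools` are hypothetical names,
not the package's API.

```python
from pathlib import Path

NOT_REGISTERED = {"load_skill", "run_analysis"}


def link_skills(source: Path, project: Path) -> list:
    """Hypothetical: symlink each skill directory into <project>/.claude/skills/."""
    target = project / ".claude" / "skills"
    target.mkdir(parents=True, exist_ok=True)
    names = []
    for skill in sorted(source.iterdir()):
        if not (skill / "SKILL.md").is_file():   # assumption: skip anything that is not a skill
            continue
        link = target / skill.name
        if not link.is_symlink() and not link.exists():   # safe to call more than once
            link.symlink_to(skill.resolve(), target_is_directory=True)
        names.append(skill.name)
    return names


def allowed_tools(registry_names, enable_analysis=False) -> list:
    """Hypothetical: registered merchant tools, plus Skill, plus Task when analysis is on."""
    tools = [f"mcp__merchant__{n}" for n in registry_names if n not in NOT_REGISTERED]
    tools.append("Skill")
    if enable_analysis:
        tools.append("Task")
    return tools


tools = allowed_tools(["apply_change", "load_skill", "run_analysis"])
# ['mcp__merchant__apply_change', 'Skill']
```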

## What differs from the Messages API runtime

- **UI arrives after the turn.** Presentation payloads, including a staged change's preview
  card, are returned in `result.ui`; staged changes are read from
  `toolset.pending_host_approvals()` rather than a stream event.
- **Earlier models are grounded by the host.** `run_turn` performs the reads that the grounding
  rules call for and appends the results to the message. When a change request ends with
  nothing staged, it sends the staging reminder as a second pass.
- **Turn close is a hook.** On an earlier model, a post-tool-batch hook ends the turn on its
  chips; on an older CLI the model writes a closing line instead.
- **Analysis is a subagent.** With `enable_analysis` on, `run-analysis` runs over the read
  tools in its own context; the analysis budgets on the config do not apply to it.
- **No Merchant context block.** Store context arrives in tool results (`get_business_snapshot`,
  `recall_memories`), and one tool description is adapted to say so.
- **Not applied here.** Memory extraction (the host calls `toolset.memory` itself) and
  `thinking_mode` (the effort is passed as `options.effort`).
- **No stray context.** `make_options` stops the CLI from loading any `CLAUDE.md` above the
  working directory.
- **Messages go as written.** `make_options` sets `verbatim_prompts` and turns file mentions
  off, so the CLI sends user text to the model unchanged.
- **Platform selection.** Set by the CLI's environment; see [`docs/deployment.md`](../../docs/deployment.md).
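
The host-side grounding and the staging reminder can be sketched as one wrapper around a send
call. The name `grounded_turn`, its callbacks, the `[name] result` layout, and the reminder
wording are all assumptions for illustration; `run_turn` chooses the reads from the grounding
rules rather than taking them as an argument.

```python
import asyncio

STAGING_REMINDER = "Nothing was staged; stage the change or say why not."  # hypothetical wording


async def grounded_turn(send, message, reads, staged, is_change_request):
    """Hypothetical: append read results, send, and remind once if nothing was staged."""
    blocks = [message]
    for name, read in reads.items():
        blocks.append(f"[{name}] {await read()}")   # assumed layout for a read result
    before = len(staged())
    reply = await send("\n\n".join(blocks))
    if is_change_request and len(staged()) == before:
        reply = await send(STAGING_REMINDER)        # second pass, sent at most once
    return reply


async def demo(is_change_request):
    """Run one turn against a scripted client that never stages anything."""
    sent = []

    async def send(text):
        sent.append(text)
        return f"reply {len(sent)}"

    async def snapshot():
        return "stub"

    reads = {"get_business_snapshot": snapshot}
    reply = await grounded_turn(send, "Mark down the slow movers", reads, list, is_change_request)
    return reply, sent


reply, sent = asyncio.run(demo(is_change_request=True))
```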

## Tests

`pytest merchant-agent/runtime-agent-sdk/tests` calls the registered tools in-process
with a scripted client and needs no credentials. The suite also compares the registered
tool surface with `merchant_agent.tools.registry` and the subagent's tools with
`ANALYSIS_READ_TOOLS`, so it fails if this package drifts behind the core.
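
A drift check of that kind might look like this sketch, assuming both sides are reduced to a
`{tool name: input schema}` dict; `surface_drift` and the sample schemas are hypothetical, not
the suite's own helpers.

```python
NOT_REGISTERED = {"load_skill", "run_analysis"}   # left out of this runtime on purpose


def surface_drift(registered, registry):
    """Hypothetical: list every difference between the registered tools and the registry."""
    expected = {name: schema for name, schema in registry.items() if name not in NOT_REGISTERED}
    problems = [f"missing: {n}" for n in sorted(expected.keys() - registered.keys())]
    problems += [f"extra: {n}" for n in sorted(registered.keys() - expected.keys())]
    problems += [
        f"schema differs: {n}"
        for n in sorted(expected.keys() & registered.keys())
        if expected[n] != registered[n]
    ]
    return problems


# Placeholder schemas: the registry has a tool this runtime has not registered.
registry = {"apply_change": {"type": "object"}, "recall_memories": {}, "load_skill": {}}
registered = {"apply_change": {"type": "object"}}
drift = surface_drift(registered, registry)   # ['missing: recall_memories']
```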
